# merchant-agent/managed-agents

The merchant agent as an Anthropic-hosted agent on the
[Managed Agents API](https://platform.claude.com/docs/en/managed-agents/overview) (beta).
The platform runs the agent loop and holds the session. The skills, prompt, and tool
contracts come from this repo. Your back-office systems stay behind an MCP server you
host, which stages every change and applies one only after the platform's approval prompt
has been answered. The agent sees what that server returns on each call and nothing else.

```
your portal  ──user.message──►  hosted agent (agent.yaml: model and effort, system.md, skills)
             ◄──agent.message, agent.custom_tool_use, requires_action──┘   │ MCP over HTTPS, credential from a vault
                                                                          ▼
                                    your infrastructure: merchant-mcp-server -> MerchantBackend
```

| Path | Contents |
|---|---|
| `merchant-agent/agent.yaml` | The manifest: 5 skills, 18 merchant tools, 4 presentation tools |
| `merchant-agent/system.md` | The system prompt, derived from `merchant_agent.prompt.build_static_system`; its header lists what differs |
| [`merchant-mcp-server/`](merchant-mcp-server/) | The reference MCP server over a `MerchantBackend`; the part you replace |
| [`scheduled-digest/`](scheduled-digest/) | A headless digest run on the Messages API runtime, for a job scheduler |
| `../../scripts/deploy_managed_agent.sh` | Resolves the manifest (`commerce_common.manifest`) and posts it; dry run by default |

## Quick start

```bash
# Run from the repo root. Dry run: print the /v1/agents body without posting it.
scripts/deploy_managed_agent.sh merchant-agent/managed-agents/merchant-agent

# Start the reference MCP server in a second terminal and leave it running.
python merchant-agent/managed-agents/merchant-mcp-server/merchant_mcp_server.py
# Serves 127.0.0.1:8201/mcp; reach it through an HTTPS tunnel or your gateway (see its README).

# Live deploy. The quotes keep the shell from reading <...> as a redirection.
export ANTHROPIC_API_KEY="<API_KEY>"
export MERCHANT_MCP_URL="https://<YOUR_HOST>/mcp"
scripts/deploy_managed_agent.sh merchant-agent/managed-agents/merchant-agent --live
```

The live deploy uploads the five skills, creates the agent, and prints its id. Sessions
need an environment and a vault holding the MCP server's credential; the platform matches
the vault entry to the manifest's server by URL.

```bash
# Headers shared by both calls.
H=(-H "content-type: application/json" -H "x-api-key: $ANTHROPIC_API_KEY"
   -H "anthropic-version: 2023-06-01" -H "anthropic-beta: managed-agents-2026-04-01")
# Create an environment with limited networking that can reach your MCP host.
curl -sS https://api.anthropic.com/v1/environments "${H[@]}" -d '{"name": "back-office",
  "config": {"type": "cloud", "networking": {"type": "limited", "allow_mcp_servers": true,
             "allowed_hosts": ["<YOUR_HOST>"]}}}'
# Start a session from the agent, the environment, and the vault.
curl -sS https://api.anthropic.com/v1/sessions "${H[@]}" -d '{"agent": "<AGENT_ID>",
  "environment_id": "<ENVIRONMENT_ID>", "vault_ids": ["<VAULT_ID>"]}'
```
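
The same host appears in `MERCHANT_MCP_URL`, the vault entry, and `allowed_hosts`, so it
helps to derive all three from one value. A minimal sketch: the function name and
`mcp.example.com` are hypothetical.

```python
from urllib.parse import urlsplit


def environment_body(mcp_url: str) -> dict:
    """Build the /v1/environments body, taking the allowed host from the MCP URL."""
    parts = urlsplit(mcp_url)
    if parts.scheme != "https" or not parts.hostname:
        raise ValueError(f"expected an https URL with a host, got {mcp_url!r}")
    networking = {
        "type": "limited",
        "allow_mcp_servers": True,
        "allowed_hosts": [parts.hostname],  # the <YOUR_HOST> part of the URL
    }
    return {"name": "back-office", "config": {"type": "cloud", "networking": networking}}


url = "https://mcp.example.com/mcp"  # hypothetical host
print(environment_body(url)["config"]["networking"]["allowed_hosts"])  # ['mcp.example.com']
```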

Once the session exists, post `user.message` events to it and read its event stream.
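
A minimal sketch of both halves, reusing the headers from the `curl` calls. The
`/sessions/<id>/events` path, the `events`/`content` body shape, and the stream being
server-sent events with one JSON object per event are assumptions; confirm them against
the API docs. The function names are hypothetical.

```python
import json
import urllib.request

API = "https://api.anthropic.com/v1"


def message_request(session_id: str, text: str, api_key: str) -> urllib.request.Request:
    """Build (but do not send) a POST carrying one user.message event."""
    # Assumption: endpoint path and body shape.
    body = {"events": [{"type": "user.message", "content": [{"type": "text", "text": text}]}]}
    return urllib.request.Request(
        f"{API}/sessions/{session_id}/events",
        data=json.dumps(body).encode(),
        headers={
            "content-type": "application/json",
            "x-api-key": api_key,
            "anthropic-version": "2023-06-01",
            "anthropic-beta": "managed-agents-2026-04-01",
        },
        method="POST",
    )


def sse_events(lines):
    """Yield one parsed object per event. Assumption: the stream is server-sent events."""
    data = []
    for raw in lines:
        line = raw.rstrip("\r\n")
        if line.startswith("data:"):
            data.append(line[len("data:"):].lstrip(" "))
        elif not line and data:  # a blank line ends the event
            yield json.loads("\n".join(data))
            data = []


sample = ['data: {"type": "agent.message"}\n', "\n"]
print([event["type"] for event in sse_events(sample)])  # ['agent.message']
```

Send the request with `urllib.request.urlopen`, and feed `sse_events` the decoded lines of
the stream response.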

## What your portal handles

- `agent.message`: assistant text; render it as chat.
- `agent.custom_tool_use`: a presentation tool call. Validate the payload against
  `merchant_agent/tools/presentation.py`; fill in metric values, alert records, and the
  change diff by id from your own systems (`merchant_agent/enrichment.py` is the
  reference join); render it; and reply with a `user.custom_tool_result`. Every call,
  `present_suggestions` included, needs a result or the session waits. The assistant's
  reply text arrives as the `agent.message` that follows the result for the suggestion
  chips. On this path the model previews a staged change with `present_change_preview`.
- `session.status_idle` with `stop_reason: requires_action`: an `always_ask` tool is
  waiting. For `apply_change`, the change is already on a preview card; the operator's
  answer there becomes your `user.tool_confirmation`, and the server applies the change
  once an approval arrives. `save_memory` pauses the same way, so dispatch on the tool name.
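
The three cases can be sketched as one dispatcher that returns the events to post back, if
any. `Portal` is a hypothetical stand-in for your UI. The idle event lists the waiting calls
by id in `stop_reason.event_ids`, so the dispatcher keeps each `agent.mcp_tool_use` event to
look up the tool name.

```python
from dataclasses import dataclass, field

PRESENTATION_TOOLS = {
    "present_metrics", "present_digest", "present_change_preview", "present_suggestions",
}


@dataclass
class Portal:
    """Hypothetical UI stub: records what it shows and returns canned operator answers."""
    card_approved: bool = False
    memory_approved: bool = False
    shown: list = field(default_factory=list)
    calls: dict = field(default_factory=dict)

    def render(self, tool: str, payload: dict) -> None:
        if tool not in PRESENTATION_TOOLS:
            raise ValueError(f"unknown presentation tool {tool}")
        self.shown.append((tool, payload))  # validation and enrichment would go here


def handle(event: dict, portal: Portal) -> list:
    """Return the reply events to post, if any."""
    kind = event["type"]
    if kind == "agent.message":
        portal.shown.append(("chat", event))
        return []
    if kind == "agent.custom_tool_use":
        try:
            portal.render(event["name"], event["input"])
            text = "rendered"
        except ValueError as exc:
            text = f"not rendered: {exc}"  # reply on failure too, or the session waits
        return [{"type": "user.custom_tool_result", "custom_tool_use_id": event["id"],
                 "content": [{"type": "text", "text": text}]}]
    if kind == "agent.mcp_tool_use":
        portal.calls[event["id"]] = event
        return []
    if kind == "session.status_idle" and event["stop_reason"]["type"] == "requires_action":
        answers = {"apply_change": portal.card_approved, "save_memory": portal.memory_approved}
        replies = []
        for call_id in event["stop_reason"]["event_ids"]:
            call = portal.calls.pop(call_id, None)
            if call is None:
                continue  # not an MCP tool call, or already answered
            allowed = answers.get(call["name"], False)  # deny a tool the portal has no prompt for
            replies.append({"type": "user.tool_confirmation", "tool_use_id": call_id,
                            "result": "allow" if allowed else "deny"})
        return replies
    return []


portal = Portal(card_approved=True)
handle({"type": "agent.mcp_tool_use", "id": "t1", "name": "save_memory"}, portal)
idle = {"type": "session.status_idle",
        "stop_reason": {"type": "requires_action", "event_ids": ["t1"]}}
print(handle(idle, portal)[0]["result"])  # deny
```

Keying the answer on the tool name keeps an approved preview card from also approving a
pending `save_memory`.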

## Tool permissions

The MCP toolset is deny-by-default: a tool the server adds is unusable until it is enabled
in the manifest. Reads and the `stage_*` tools run without confirmation, because staging
records a proposal and changes nothing live; `discard_change` runs the same way.
`apply_change` and `save_memory` are `always_ask`, and the pause on `apply_change` is
this path's approval surface. For that reason the server's `default_config` sets
`require_host_approval=False`; a config you pass to `build_server` has to set it too, or
every apply is held. The provenance and guardrail checks run on every stage and every
apply either way.
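
A toy model of that ordering, not the server's code: `Config`, `ChangeStore`, the price
check, and the status strings are hypothetical, and the `True` default for
`require_host_approval` is inferred from the held-apply behavior described here.

```python
from dataclasses import dataclass


@dataclass
class Config:
    require_host_approval: bool = True  # assumption: held unless explicitly turned off


def check(change: dict) -> None:
    """Hypothetical stand-in for the provenance and guardrail checks."""
    if change["price"] <= 0:
        raise ValueError("price must be positive")


class ChangeStore:
    """Hypothetical store that keeps staged proposals apart from live prices."""

    def __init__(self, config: Config) -> None:
        self.config = config
        self.staged = {}
        self.live = {}

    def stage(self, change_id: str, change: dict) -> str:
        check(change)  # runs on every stage
        self.staged[change_id] = change  # a proposal only; live data is untouched
        return "staged"

    def apply(self, change_id: str) -> str:
        change = self.staged[change_id]
        check(change)  # runs again on every apply, whatever the config says
        if self.config.require_host_approval:
            return "held"  # the change stays staged
        self.live[change["sku"]] = change["price"]
        del self.staged[change_id]
        return "applied"


for config in (Config(), Config(require_host_approval=False)):
    store = ChangeStore(config)
    store.stage("c1", {"sku": "A-1", "price": 19.0})
    print(store.apply("c1"))  # "held" for the first config, "applied" for the second
```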

- **Merchant tools** (from the `merchant` MCP server): `get_business_snapshot`, `query_metrics`, `get_campaign_performance`, `search_listings`, `get_listing`, `get_inventory_alerts`, `get_order_issues`, `get_pricing_context`, `get_pending_changes`, `recall_memories`, `stage_listing_update`, `stage_price_update`, `stage_inventory_action`, `stage_promotion`, `stage_campaign`, `discard_change`, `save_memory`, `apply_change`.
- **Presentation tools** (custom tools your portal executes): `present_metrics`, `present_digest`, `present_change_preview`, `present_suggestions`.

Of the built-in agent tools, only `read` is enabled; the platform uses it to load skill bodies.
`run_analysis` is not on this path: the manifest declares no such tool, and `system.md`
carries no analysis rule.
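
The merchant toolset's policy amounts to an allowlist lookup that falls back to denial. A
minimal sketch: the tool names and `always_ask` come from this section, while the `run` and
`deny` labels, the `permission` function, and `refund_order` are hypothetical and do not
mirror the manifest's syntax.

```python
READS = {
    "get_business_snapshot", "query_metrics", "get_campaign_performance", "search_listings",
    "get_listing", "get_inventory_alerts", "get_order_issues", "get_pricing_context",
    "get_pending_changes", "recall_memories",
}
STAGING = {
    "stage_listing_update", "stage_price_update", "stage_inventory_action",
    "stage_promotion", "stage_campaign",
}

# "run" is a hypothetical label for tools that need no confirmation.
ENABLED = {name: "run" for name in READS | STAGING | {"discard_change"}}
ENABLED.update(apply_change="always_ask", save_memory="always_ask")


def permission(tool: str) -> str:
    """Look the tool up by exact name; anything not enabled is denied."""
    return ENABLED.get(tool, "deny")


print(permission("stage_promotion"))  # run
print(permission("apply_change"))     # always_ask
print(permission("refund_order"))     # deny (hypothetical tool newly added by the server)
```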

## Keeping the manifest in sync

The manifest references `../../skills/`, so skill edits ship with the next deploy.
`system.md` is derived from `merchant_agent.prompt`, and the custom tools in `agent.yaml`
are derived from `merchant_agent.tools.registry`. `scripts/check.py` compares both files,
and the tool lists above, with their sources. The MCP server reads its tool descriptions
from the registry at startup.
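
One way such a list comparison could work, as a sketch rather than what `scripts/check.py`
does: the function names, the `Demo tools` line, and the registry set are hypothetical, and
it assumes each list is a single bullet whose names follow `): `.

```python
import re


def listed_tools(readme: str, label: str) -> set:
    """Return the backticked names on the bullet that starts with the bold label."""
    for line in readme.splitlines():
        if line.startswith(f"- **{label}**"):
            # Assumption: names follow "): ", which skips backticks in the parenthetical.
            names = line.partition("): ")[2]
            return set(re.findall(r"`([a-z_]+)`", names))
    raise LookupError(f"no bullet labeled {label!r}")


def drift(documented: set, source: set) -> dict:
    """Report names missing from the README and names it still lists but the source dropped."""
    return {"missing": sorted(source - documented), "stale": sorted(documented - source)}


readme = "- **Demo tools** (from the `demo` server): `alpha`, `beta`."  # hypothetical
registry = {"alpha", "gamma"}  # hypothetical stand-in for the registry's names
print(drift(listed_tools(readme, "Demo tools"), registry))
# {'missing': ['gamma'], 'stale': ['beta']}
```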

[`docs/safety.md`](../../docs/safety.md) covers what the server enforces; the identity
section of the server's README describes the change a production deployment makes.
