# merchant-mcp-server

The MCP server a hosted merchant agent calls. It exposes the merchant tools over a
`MerchantBackend` and runs them through `merchant_agent.executor`, with one executor, and
therefore one provenance record, per connection. Each tool is listed with the registry's
description and input schema, so the hosted agent sees the same contract as the other two
paths. By default, the server serves the retail example's mock merchant.

```
hosted agent  ──MCP (streamable HTTP)──►  merchant_mcp_server.py  ──►  MerchantBackend  ──►  your systems
```
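
A minimal sketch of what one executor per connection means for provenance. `Executor`,
`ExecutorPool`, the connection ids, and the set-of-ids record are hypothetical stand-ins,
not the types in `merchant_agent.executor`.

```python
from dataclasses import dataclass, field


@dataclass
class Executor:
    """Hypothetical stand-in: an executor that owns one provenance record."""

    provenance: set[str] = field(default_factory=set)  # assumed shape: ids read so far


class ExecutorPool:
    """Hypothetical helper that keeps one executor per connection."""

    def __init__(self) -> None:
        self._executors: dict[str, Executor] = {}

    def for_connection(self, connection_id: str) -> Executor:
        # Create the executor on first use, then reuse it for that connection.
        if connection_id not in self._executors:
            self._executors[connection_id] = Executor()
        return self._executors[connection_id]

    def close(self, connection_id: str) -> None:
        # Dropping the executor also drops its provenance record.
        self._executors.pop(connection_id, None)


pool = ExecutorPool()
pool.for_connection("a").provenance.add("listing-1")
print("listing-1" in pool.for_connection("a").provenance)  # True
print("listing-1" in pool.for_connection("b").provenance)  # False
```

Under this model, a read on one connection never counts as provenance on another.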

| Tool | Kind |
|---|---|
| `get_business_snapshot` | read; records the values `present_metrics` resolves |
| `query_metrics` | read; records the values `present_metrics` resolves |
| `get_campaign_performance` | read; records campaign provenance |
| `search_listings` | read; records listing provenance |
| `get_listing` | read; records provenance and the full-record read an edit needs |
| `get_inventory_alerts` | read |
| `get_order_issues` | read |
| `get_pricing_context` | read |
| `get_pending_changes` | read; records change provenance |
| `recall_memories` | read |
| `stage_listing_update` | staged write; provenance plus a `get_listing` read; guardrails |
| `stage_price_update` | staged write; provenance; guardrails |
| `stage_inventory_action` | staged write; provenance; guardrails |
| `stage_promotion` | staged write; provenance; depth cap; guardrails |
| `stage_campaign` | staged write; provenance when it names a campaign; guardrails |
| `discard_change` | write; change provenance |
| `save_memory` | write; validated and filtered; `always_ask` |
| `apply_change` | live write; change provenance; guardrails re-checked; `always_ask` |
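
The provenance rules in the table can be sketched as two levels of read. This assumes a
price update is gated on listing provenance; `ListingProvenance`, the `refuse_*` helpers,
and the messages are hypothetical, not the executor's API.

```python
from collections.abc import Iterable
from dataclasses import dataclass, field
from typing import Optional


@dataclass
class ListingProvenance:
    """Hypothetical record of which listings this connection has read."""

    seen: set[str] = field(default_factory=set)        # any listing read
    fully_read: set[str] = field(default_factory=set)  # full-record reads only

    def record_search(self, listing_ids: Iterable[str]) -> None:
        # Models search_listings: provenance only.
        self.seen.update(listing_ids)

    def record_get(self, listing_id: str) -> None:
        # Models get_listing: provenance plus the full-record read.
        self.seen.add(listing_id)
        self.fully_read.add(listing_id)


def refuse_price_update(record: ListingProvenance, listing_id: str) -> Optional[str]:
    """Hypothetical gate: return a refusal reason, or None when staging may proceed."""
    # Assumption: listing provenance is what a price update requires.
    return None if listing_id in record.seen else "no provenance"


def refuse_listing_update(record: ListingProvenance, listing_id: str) -> Optional[str]:
    """Hypothetical gate: provenance first, then the full-record read."""
    if listing_id not in record.seen:
        return "no provenance"
    if listing_id not in record.fully_read:
        return "needs a get_listing read"
    return None


record = ListingProvenance()
record.record_search(["listing-1"])
print(refuse_price_update(record, "listing-1"))    # None
print(refuse_listing_update(record, "listing-1"))  # needs a get_listing read
record.record_get("listing-1")
print(refuse_listing_update(record, "listing-1"))  # None
```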

Guardrails run twice: when the backend stages a change (`ChangeLedger`,
`merchant_agent.changes`) and again at apply time, in `check_apply_change`
(`merchant_agent.gates`). Presentation tools are custom tools in the manifest, executed by
the portal, so none are served here and `stage_shows_preview` is off. There is no
`load_skill`, because the platform loads skills itself, and no `run_analysis`.
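
A minimal sketch of checking a guardrail at both stage and apply, assuming a single
percentage cap on price moves. `PriceChange`, `Ledger`, `within_cap`, and the cap values
are hypothetical; they are not `ChangeLedger` or `check_apply_change`.

```python
from dataclasses import dataclass


@dataclass(frozen=True)
class PriceChange:
    """Hypothetical staged change, with prices in integer cents."""

    old_cents: int
    new_cents: int


def within_cap(change: PriceChange, cap_pct: int) -> bool:
    # Hypothetical guardrail: the move is at most cap_pct percent of the old price.
    return abs(change.new_cents - change.old_cents) * 100 <= cap_pct * change.old_cents


class Ledger:
    """Hypothetical ledger that checks the cap when staging and when applying."""

    def __init__(self, stage_cap_pct: int) -> None:
        self._stage_cap_pct = stage_cap_pct
        self._changes: list[PriceChange] = []

    def stage(self, change: PriceChange) -> int:
        # First check: an out-of-bounds change never enters the ledger.
        if not within_cap(change, self._stage_cap_pct):
            raise ValueError("guardrail refused the change at stage time")
        self._changes.append(change)
        return len(self._changes) - 1  # the list index serves as the change id

    def may_apply(self, change_id: int, apply_cap_pct: int) -> bool:
        # Second check: re-run the guardrail against the apply-time limit.
        return within_cap(self._changes[change_id], apply_cap_pct)


ledger = Ledger(stage_cap_pct=20)
change_id = ledger.stage(PriceChange(old_cents=1000, new_cents=1150))  # a 15% rise
print(ledger.may_apply(change_id, apply_cap_pct=20))  # True
print(ledger.may_apply(change_id, apply_cap_pct=10))  # False
```

The last line shows the cost of mismatched limits: a change can stage cleanly and still be
refused at apply.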

## Run

```bash
python merchant-agent/managed-agents/merchant-mcp-server/merchant_mcp_server.py   # 127.0.0.1:8201/mcp
```

Environment variables: `MERCHANT_MCP_HOST`, `MERCHANT_MCP_PORT`, `MERCHANT_MCP_MERCHANT_ID`,
`MERCHANT_MCP_OPERATOR`, `MERCHANT_MCP_SESSION_ID`, `MERCHANT_MCP_MEMORY_FILE`.

The server refuses any host other than loopback unless you set
`MERCHANT_MCP_UNSAFE_ALLOW_NO_AUTH=1`, which asserts that your authenticating gateway is in
front of it (`commerce_common.mcp_server`). During development, reach it through an HTTPS
tunnel that terminates on loopback and rewrites the `Host` header to `127.0.0.1:<port>`;
otherwise the server's DNS-rebinding check answers 421.
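
The two checks can be sketched as follows. `may_serve`, `host_status`, and `is_loopback` are
hypothetical helpers rather than the code in `commerce_common.mcp_server`, and the
tunnel hostname is a placeholder.

```python
import ipaddress
from collections.abc import Mapping
from http import HTTPStatus


def is_loopback(host: str) -> bool:
    try:
        return ipaddress.ip_address(host).is_loopback
    except ValueError:
        return False  # not an IP address


def may_serve(env: Mapping[str, str]) -> bool:
    """Hypothetical startup check: loopback, or the explicit opt-out."""
    host = env.get("MERCHANT_MCP_HOST", "127.0.0.1")
    return is_loopback(host) or env.get("MERCHANT_MCP_UNSAFE_ALLOW_NO_AUTH") == "1"


def host_status(host_header: str, port: int) -> int:
    """Hypothetical per-request check; 421 unless Host is 127.0.0.1:<port>."""
    if host_header == f"127.0.0.1:{port}":
        return HTTPStatus.OK.value
    return HTTPStatus.MISDIRECTED_REQUEST.value


print(may_serve({"MERCHANT_MCP_HOST": "0.0.0.0"}))  # False
print(host_status("tunnel.example.com", 8201))      # 421
print(host_status("127.0.0.1:8201", 8201))          # 200
```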

## Your backend

```python
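from merchant_mcp_server import build_server
from my_backend import MyMemoryStore, MyMerchantBackend  # hypothetical module: your own classes

# Serve your backend and memory store instead of the mock merchant.
server = build_server(backend=MyMerchantBackend(), memory_store=MyMemoryStore())
server.run(transport="streamable-http")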
```

`build_server` also takes a `MerchantAgentConfig` and a `memory_write_filter`. Apply
re-checks the config's guardrail limits, so keep them identical to the limits the backend
stages under. `default_config` sets `require_host_approval=False`, because on this path the
approval is the platform's `always_ask` prompt on `apply_change`. A config you pass is used
as given, so set `require_host_approval=False` in it too; otherwise every apply is held
(the server prints a notice at startup). What the executor enforces is listed in
[`docs/safety.md`](../../../docs/safety.md).
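
A minimal model of why a passed config can hold every apply. `Config`, `resolve_config`, and
`apply_outcome` are hypothetical stand-ins, and the `True` default on the field is an
assumption about `MerchantAgentConfig`.

```python
from dataclasses import dataclass
from typing import Optional


@dataclass(frozen=True)
class Config:
    """Hypothetical stand-in for MerchantAgentConfig, reduced to one field."""

    require_host_approval: bool = True  # assumed default


def resolve_config(config: Optional[Config]) -> Config:
    # No config: fall back to the server default, which turns host approval off.
    # A passed config is returned untouched.
    return Config(require_host_approval=False) if config is None else config


def apply_outcome(config: Config) -> str:
    # Models the stated behavior: with host approval required, the apply is held.
    return "held" if config.require_host_approval else "applied"


print(apply_outcome(resolve_config(None)))      # applied
print(apply_outcome(resolve_config(Config())))  # held
print(apply_outcome(resolve_config(Config(require_host_approval=False))))  # applied
```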

## Identity

The reference server acts for one store and one operator, named by
`MERCHANT_MCP_MERCHANT_ID` and `MERCHANT_MCP_OPERATOR`; the ledger stamps the operator on
every change. A production server derives both from the authenticated request, builds a
`MerchantSessionContext` from them per connection, and keys the executor, the ledger, and
memory by that identity. Neither is ever a tool argument. Put the server behind HTTPS
with a credential registered in a Managed Agents vault.
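
A minimal sketch of deriving identity from the request and keying a ledger by it. `Identity`,
`authenticate`, `Connection`, the bearer-token table, and `record_change` are all
hypothetical; the table stands in for whatever credential check your gateway performs.

```python
from collections.abc import Mapping
from dataclasses import dataclass


@dataclass(frozen=True)
class Identity:
    """Hypothetical stand-in for the identity behind a MerchantSessionContext."""

    merchant_id: str
    operator: str


# Hypothetical token table standing in for real credential verification.
TOKENS = {"token-a": Identity("store-1", "alice"), "token-b": Identity("store-2", "bob")}


def authenticate(headers: Mapping[str, str]) -> Identity:
    # Assumption: the credential arrives as "Authorization: Bearer <token>".
    scheme, _, token = headers.get("Authorization", "").partition(" ")
    if scheme != "Bearer" or token not in TOKENS:
        raise PermissionError("unauthenticated request")
    return TOKENS[token]


class Connection:
    """Hypothetical per-connection state, bound to one identity when created."""

    def __init__(self, headers: Mapping[str, str], ledgers: dict[Identity, list[dict]]) -> None:
        self.identity = authenticate(headers)
        self._ledger = ledgers.setdefault(self.identity, [])  # ledger keyed by identity

    def record_change(self, listing_id: str, price_cents: int) -> dict:
        # No merchant or operator parameter: the stamp comes from the connection.
        entry = {
            "listing_id": listing_id,
            "price_cents": price_cents,
            "operator": self.identity.operator,
        }
        self._ledger.append(entry)
        return entry


ledgers: dict[Identity, list[dict]] = {}
conn = Connection({"Authorization": "Bearer token-a"}, ledgers)
print(conn.record_change("listing-1", 1299)["operator"])  # alice
```

Because neither the merchant nor the operator is a tool argument, the agent cannot name another store or
operator in a call.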

Tests: `pytest merchant-agent/managed-agents/merchant-mcp-server/tests` connects over an
in-memory MCP session and exercises the table above.
