# scheduled-digest

`run_morning_digest.py` runs the digest without an operator. It executes one
`MerchantAgent` turn (`merchant_agent_runtime`, the Messages API runtime) over the retail
example's mock merchant, asking what needs attention today. It prints the reply and the
`present_digest` payload; `--out FILE` also writes the whole result (prompt, text, digest,
other components) as JSON.

Three environment variables set the session it runs as: `MERCHANT_ID` (default
`acme-retail`), `MERCHANT_OPERATOR` (default `scheduled-digest`), and `MERCHANT_TIMEZONE`
(when unset, the machine's local date counts as today). To run against your own store,
replace `build_demo_agent` with a function that returns a `MerchantAgent` over your own
`MerchantBackend`.

```bash
python merchant-agent/managed-agents/scheduled-digest/run_morning_digest.py --out digest.json
```
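
A minimal sketch of how the three session variables could resolve, to show what the
defaults mean in practice. `session_settings` is a hypothetical helper, not the script's
own code.

```python
from collections.abc import Mapping


def session_settings(env: Mapping[str, str]) -> tuple[str, str, str | None]:
    """Hypothetical helper: return (merchant_id, operator, timezone) from env vars."""
    merchant_id = env.get("MERCHANT_ID", "acme-retail")
    operator = env.get("MERCHANT_OPERATOR", "scheduled-digest")
    # Unset (None): the machine's local date counts as today.
    tz_name = env.get("MERCHANT_TIMEZONE")
    return merchant_id, operator, tz_name
```

Call it as `session_settings(os.environ)`. Setting the timezone matters when the runner's
clock is in a different zone from the store, since the two dates can differ near midnight.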

Credentials: the runtime's default client reads `ANTHROPIC_API_KEY` or
`ANTHROPIC_AUTH_TOKEN`. Exit status 2 means no credential worked; exit status 1 means any
other failure.
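
One way a wrapper might use that split, as a sketch: retry on status 1 and stop at once on
status 2. `DIGEST_CMD`, `run_with_retries`, the attempt count, and the delay are
hypothetical choices, not part of this example.

```python
import subprocess
import sys
import time

# Hypothetical constant: the command from this README, run from the repository root.
DIGEST_CMD = [
    sys.executable,
    "merchant-agent/managed-agents/scheduled-digest/run_morning_digest.py",
    "--out",
    "digest.json",
]


def run_with_retries(cmd: list[str], attempts: int = 3, delay_s: float = 60.0) -> int:
    """Hypothetical helper: rerun `cmd` while it exits 1 and return the last status."""
    status = 1
    for attempt in range(1, attempts + 1):
        status = subprocess.run(cmd).returncode
        if status != 1:
            # Success (0), a credential failure (2), or any other status ends the loop.
            return status
        if attempt < attempts:
            time.sleep(delay_s)
    return status
```

A job could end with `sys.exit(run_with_retries(DIGEST_CMD))`. Status 2 is not retried
because a rerun would present the same credential.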

- Run the script from any job runner on the store's morning schedule, with the credential
  supplied from the runner's secret store.
- Keep the `--out` file as the job's artifact and let the exit status drive retries.
  Retries are safe to schedule: the config the script builds keeps `require_host_approval`
  on and the session starts with nothing approved, so a repeat run can stage a change but
  never apply one.
- Deliver the `digest` field to systems and the text to people. When a tool returned an
  item's `ref_id` during the turn, that item carries the matching listing or change record
  (`enrich_digest`).
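
The delivery step can be sketched as reading the `--out` file and routing its two parts.
This assumes the reply is stored under a top-level `text` key next to `digest`; `deliver`
and its two callbacks are hypothetical.

```python
import json
from collections.abc import Callable
from pathlib import Path
from typing import Any


def deliver(
    out_file: Path,
    to_systems: Callable[[Any], None],
    to_people: Callable[[str], None],
) -> None:
    """Hypothetical helper: route the saved result to its two audiences."""
    result = json.loads(out_file.read_text(encoding="utf-8"))
    # The structured payload goes to machines unchanged.
    to_systems(result["digest"])
    # Assumption: the human-readable reply is under the "text" key.
    to_people(result["text"])
```

For a dry run, `deliver(Path("digest.json"), print, print)` prints both parts.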

Tests: `merchant-agent/runtime-messages-api/tests/test_scheduled_digest.py` runs
`run_digest` against `commerce_common.testing.FakeClient`.
